# Bootstrap endpoint — Python reference

A minimal FastAPI implementation of the Claude in Office `/bootstrap` endpoint.
It validates the caller's Entra ID token and returns per-employee `skills` and
`mcp_servers` from a simple first-match role-based access control (RBAC) table.
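
As a rough picture of what token validation involves, here is a minimal sketch of the
claim checks that typically follow signature verification. `check_claims` and its
`audience` parameter are hypothetical, not taken from `app.py`, and the sketch assumes
a v2.0 token whose signature a JWT library has already verified against the tenant's keys.
The library also handles the `exp` check; don't hand-roll it.

```python
def check_claims(claims: dict, tenant_id: str, audience: str) -> str:
    """Hypothetical helper: return the caller's object ID or raise PermissionError.

    Assumption: `claims` comes from a token whose signature and `exp` are already verified.
    """
    # Assumption: v2.0 issuer format (v1.0 tokens use sts.windows.net instead).
    issuer = f"https://login.microsoftonline.com/{tenant_id}/v2.0"
    if claims.get("iss") != issuer or claims.get("tid") != tenant_id:
        raise PermissionError("token was issued by a different tenant")
    if claims.get("aud") != audience:
        raise PermissionError("token was issued for a different application")
    if not claims.get("oid"):
        raise PermissionError("token has no object ID")
    return claims["oid"]
```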

## Run against your real Entra tenant

```bash
pip install -r requirements.txt
# Find your tenant ID:
python get_tenant_id.py you@yourcompany.com
export TENANT_ID="<your-tenant-guid>"
python app.py
```

## Run locally with a fake token

```bash
pip install -r requirements.txt
export TENANT_ID=dev-tenant
TOKEN=$(python mint_dev_token.py --oid alice --group investment-banking)
DEV_JWKS_PATH=dev_jwks.json python app.py &
sleep 2  # give the background server time to start listening
curl -H "Authorization: Bearer $TOKEN" \
     -H "X-Claude-User-Agent: claude-word/1.0.0" \
     http://127.0.0.1:8080/bootstrap
```
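
If the response is not what you expect, it can help to look at the claims the token
actually carries. A minimal sketch, assuming the token is a standard three-part JWT;
`peek_claims` is a hypothetical helper that is not part of this example, and it does
**not** verify the signature, so use it for debugging only.

```python
import base64
import json


def peek_claims(token: str) -> dict:
    """Hypothetical debugging helper: decode a JWT payload WITHOUT verifying it."""
    # Assumption: the token has the standard header.payload.signature form.
    payload = token.split(".")[1]
    # JWT segments are base64url with the padding stripped, so restore it first.
    padded = payload + "=" * (-len(payload) % 4)
    return json.loads(base64.urlsafe_b64decode(padded))
```

Saved under a hypothetical name such as `peek.py`, it can be run with
`python -c 'import sys, peek; print(peek.peek_claims(sys.argv[1]))' "$TOKEN"`.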

## Customize

Everything you need to change lives in **`config.py`** — `app.py` should not need edits.

- Edit `SKILLS` and `MCP_SERVERS`: together they are the full catalog you can hand out.
- Edit `RULES`: the first matching rule wins, and the last rule, with an empty `when: {}`, is the default.
- Replace the placeholder group and user names in `RULES` with your real Entra object IDs (GUIDs).
- Group membership is read from the token's `groups` claim, which is **not** in Entra
  tokens by default. Enable it for your app under
  *App registration → Token configuration → Add groups claim*. If your tenant still
  doesn't emit it, swap the `groups = ...` line in `app.py` for a lookup against
  your internal directory.
- Rules can be scoped per Office host with `"app": "word" | "excel" | "powerpoint"`.
  The host is parsed from the `X-Claude-User-Agent` header the add-in sends.
- Swap the in-memory `RULES` for your real source of truth (DB, config service, etc.).

## Security

`DEV_JWKS_PATH` makes the server trust a self-issued signing key instead of
Microsoft's keys, so anyone holding that key can mint a token for any user or group.
When it is set, the server refuses to start unless bound to `127.0.0.1`. **Never**
set it in a deployed environment.
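
A minimal sketch of such a startup guard, worth keeping if you port this endpoint to
another stack. `check_dev_mode` and its parameters are hypothetical, not the code in
`app.py`.

```python
from typing import Mapping


def check_dev_mode(env: Mapping[str, str], host: str) -> None:
    """Hypothetical guard: call with os.environ and the bind host before serving."""
    # Allow only the exact loopback address; 0.0.0.0 would expose the dev key path.
    if env.get("DEV_JWKS_PATH") and host != "127.0.0.1":
        raise RuntimeError(
            f"DEV_JWKS_PATH is set; refusing to bind to {host} instead of 127.0.0.1"
        )
```

The check only sees the bind address: a reverse proxy or tunnel in front of
`127.0.0.1` would still expose the server, so it does not replace leaving the variable unset.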
